# Individual Contributor License Agreement ("Agreement") v2.2

Thank you for your interest in the k12-teacher-skills project (the "Project"), owned and managed by Anthropic, PBC (the "Company"). To clarify the intellectual property license granted with Contributions from any person or entity, the Company must have on file a signed Contributor License Agreement ("CLA") from each Contributor, indicating agreement with the license terms below. This agreement is for your protection as a Contributor as well as the protection of the Company and its users. It does not change your rights to use your own Contributions for any other purpose.

You accept and agree to the following terms and conditions for Your Contributions (present and future) that You submit to the Company. In return, the Company shall not use Your Contributions in a way that is contrary to the public benefit or inconsistent with its bylaws in effect at the time of the Contribution. Except for the license granted herein to the Company and recipients of software distributed by the Company, You reserve all right, title, and interest in and to Your Contributions.

## 1. Definitions

"You" (or "Your") shall mean the copyright owner or legal entity authorized by the copyright owner that is making this Agreement with the Company. For legal entities, the entity making a Contribution and all other entities that control, are controlled by, or are under common control with that entity are considered to be a single Contributor. For the purposes of this definition, "control" means (i) the power, direct or indirect, to cause the direction or management of such entity, whether by contract or otherwise, or (ii) ownership of fifty percent (50%) or more of the outstanding shares, or (iii) beneficial ownership of such entity.

"Contribution" shall mean any original work of authorship, including any modifications or additions to an existing work, that is intentionally submitted by You to the Company for inclusion in, or documentation of, any of the products owned or managed by the Company (the "Work"). For the purposes of this definition, "submitted" means any form of electronic, verbal, or written communication sent to the Company or its representatives, including but not limited to communication on electronic mailing lists, source code control systems, and issue tracking systems that are managed by, or on behalf of, the Company for the purpose of discussing and improving the Work, but excluding communication that is conspicuously marked or otherwise designated in writing by You as "Not a Contribution."

## 2. Grant of Copyright License

Subject to the terms and conditions of this Agreement, You hereby grant to the Company and to recipients of software distributed by the Company a perpetual, worldwide, non-exclusive, no-charge, royalty-free, irrevocable copyright license to reproduce, prepare derivative works of, publicly display, publicly perform, sublicense, and distribute Your Contributions and such derivative works.

## 3. Grant of Patent License

Subject to the terms and conditions of this Agreement, You hereby grant to the Company and to recipients of software distributed by the Company a perpetual, worldwide, non-exclusive, no-charge, royalty-free, irrevocable (except as stated in this section) patent license to make, have made, use, offer to sell, sell, import, and otherwise transfer the Work, where such license applies only to those patent claims licensable by You that are necessarily infringed by Your Contribution(s) alone or by combination of Your Contribution(s) with the Work to which such Contribution(s) was submitted. If any entity institutes patent litigation against You or any other entity (including a cross-claim or counterclaim in a lawsuit) alleging that Your Contribution, or the Work to which You have contributed, constitutes direct or contributory patent infringement, then any patent licenses granted to that entity under this Agreement for that Contribution or Work shall terminate as of the date such litigation is filed.

## 4. Legal Entitlement

You represent that You are legally entitled to grant the above license. If Your employer(s) has rights to intellectual property that You create that includes Your Contributions, You represent that You have received permission to make Contributions on behalf of that employer, that Your employer has waived such rights for Your Contributions to the Company, or that Your employer has executed a separate Corporate CLA with the Company.

## 5. Original Creation

You represent that each of Your Contributions is Your original creation (see section 7 for submissions on behalf of others). You represent that Your Contribution submissions include complete details of any third-party license or other restriction (including, but not limited to, related patents and trademarks) of which you are personally aware and which are associated with any part of Your Contributions.

## 6. Support and Warranties

You are not expected to provide support for Your Contributions, except to the extent You desire to provide support. You may provide support for free, for a fee, or not at all. Unless required by applicable law or agreed to in writing, You provide Your Contributions on an "AS IS" BASIS, WITHOUT WARRANTIES OR CONDITIONS OF ANY KIND, either express or implied, including, without limitation, any warranties or conditions of TITLE, NON-INFRINGEMENT, MERCHANTABILITY, or FITNESS FOR A PARTICULAR PURPOSE.

## 7. Third-Party Work

Should You wish to submit work that is not Your original creation, You may submit it to the Company separately from any Contribution, identifying the complete details of its source and of any license or other restriction (including, but not limited to, related patents, trademarks, and license agreements) of which You are personally aware, and conspicuously marking the work as "Submitted on behalf of a third-party: [named here]".

## 8. Notification

You agree to notify the Company of any facts or circumstances of which You become aware that would make these representations inaccurate in any respect.
