# Code of Conduct

## Our commitment

We are committed to providing a welcoming and respectful environment for everyone who participates in this project, regardless of age, body size, disability, ethnicity, gender identity and expression, level of experience, nationality, personal appearance, race, religion, or sexual identity and orientation.

## Expected behavior

* Use welcoming and inclusive language.
* Respect differing viewpoints and experiences.
* Accept constructive criticism gracefully.
* Focus on what is best for the community and the project.
* Show empathy toward other community members.

## Unacceptable behavior

* Harassment (public or private), intimidation, or discrimination in any form.
* Trolling, insulting or derogatory comments, and personal or political attacks.
* Publishing others' private information without explicit permission.
* Other conduct that could reasonably be considered inappropriate in a professional setting.

## Scope

This Code of Conduct applies to all project spaces, including issues, pull requests, discussions, and any other communication channels associated with this project. It also applies when an individual represents the project in public spaces.

## Reporting

If you experience or witness unacceptable behavior, contact support@anthropic.com.

## Enforcement

Participants who violate this Code of Conduct may be warned, temporarily banned, or permanently barred from participating in the project, as determined by the project maintainers. Maintainers who do not follow or enforce this Code of Conduct may face the same consequences.

## Attribution

This Code of Conduct is adapted from the Contributor Covenant, version 2.1.