# Contributing to k12-teacher-skills

Thank you for your interest in contributing. This document explains the process and what to expect.

## Contributor License Agreement

Before we can accept your contribution, you must sign our Contributor License Agreement. The CLA bot will prompt you on your first pull request; sign by replying to the bot's comment. This is a one-time requirement per contributor.

If you are contributing on behalf of your employer and your employer may have rights in your contribution, your employer should sign our Corporate CLA. Contact opensource-cla@anthropic.com to arrange this.

## Getting started

### Prerequisites

None.

### Development setup

```
git clone https://github.com/anthropics/k12-teacher-skills
```

### Running tests

To test a skill, or your changes to one, load it into Claude and check that it behaves as expected.

## How to contribute

### Reporting issues

Open an issue on GitHub. When reporting a bug, include steps to reproduce, expected behavior, actual behavior, environment details, and relevant logs or error messages.
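
As a convenience, here is a minimal sketch that prints a report skeleton covering those items. The function name `bug_report_template`, the section headings, and the choice of environment fields (OS and commit) are assumptions for illustration, not an official issue template.

```shell
# Hypothetical helper: print a bug-report skeleton to paste into a GitHub issue.
# Assumption: the OS and the current commit are useful environment details.
bug_report_template() {
  # Fall back to "unknown" when run outside a Git checkout.
  commit=$(git rev-parse --short HEAD 2>/dev/null || echo unknown)
  cat <<EOF
## Steps to reproduce

## Expected behavior

## Actual behavior

## Environment
- OS: $(uname -sr)
- Commit: ${commit}

## Logs or error messages
EOF
}

bug_report_template
```

Run it from your clone so the commit is filled in, then complete the empty sections.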

### Submitting pull requests

1. Fork the repository and create a branch from `main`.
2. Make your changes, following the code style guidelines below.
3. Add or update tests as appropriate.
4. Update documentation if your change affects public APIs or user-facing behavior.
5. Run the test suite and confirm all tests pass.
6. Open a pull request with a clear description of the change and its motivation.
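
The Git side of these steps can be sketched as two small shell functions. This is one possible workflow, assuming the `origin` remote is your fork and a remote named `upstream` points at this repository (for example, via `git remote add upstream https://github.com/anthropics/k12-teacher-skills`). The names `start_branch` and `publish_branch` are hypothetical helpers, not part of this project.

```shell
# Assumption: "origin" is your fork and "upstream" is the main repository.

# Hypothetical helper: create a branch from the latest upstream main.
# --no-track keeps the new branch from tracking upstream/main.
start_branch() {
  git fetch upstream && git checkout --no-track -b "$1" upstream/main
}

# Hypothetical helper: push the current branch to your fork and track it there.
publish_branch() {
  git push -u origin "$(git rev-parse --abbrev-ref HEAD)"
}
```

For example, run `start_branch my-change` (a placeholder branch name), commit your work, run `publish_branch`, and then open the pull request on GitHub. Branching from `upstream/main` rather than your fork's `main` avoids starting from a stale copy.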


## Review process

All pull requests require review from at least one maintainer before merging. We aim to provide initial feedback within one to two weeks.

## Questions

Open a discussion on GitHub.