# Agent Skills for K-12 Teachers
Source code and evaluation framework for the agent skills included with [Claude for Teachers](https://claude.com/solutions/teachers).

This repo includes four skills:
- `k12-lesson-plan-creation`: Builds classroom-ready, standards-aligned lesson plans, optionally aligned to a teacher's curriculum
- `k12-lesson-differentiation`: Adapts an existing lesson into tiered versions (below / at / above proficiency level) and for specific student needs, keeping core content consistent across tiers
- `k12-lesson-prep`: A prep partner for a lesson the teacher already has; works through the key student task with them and leaves a short teacher-only prep note
- `k12-check-for-understanding`: Builds a 1–3 item formative check for a math standard, with distractors drawn from documented misconceptions and a teacher guide routing each response to a next step

Where noted, materials in this repo were co-developed by Anthropic and Learning Commons, who collaborated to help Claude create classroom materials that are grounded in academic standards and follow best practices from learning science research.

The skills are written to make effective use of the Learning Commons Knowledge Graph [Claude connector](https://claude.com/connectors/learning-commons-knowledge-graph), which is included for all teachers using Claude for Teachers. This connector gives Claude access to academic standards across all 50 states and the progressions beneath them. If your environment does not have access to these tools, adapt the skills accordingly.
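
One way to start adapting the skills is to find which files in a local clone mention the connector. Below is a minimal sketch, assuming the skill files refer to it by a name containing "Learning Commons" or "Knowledge Graph"; `find_connector_refs` is a hypothetical helper, not part of this repo.

```shell
# Hypothetical helper: list files under a directory that mention the connector.
# Assumption: the files name it as "Learning Commons" or "Knowledge Graph",
# with a space, underscore, hyphen, or nothing between the two words.
find_connector_refs() {
  # -r recurse, -l print file names only, -i ignore case, -E extended regex
  grep -rliE 'learning[ _-]?commons|knowledge[ _-]?graph' "$1" | sort
}
```

For example, run `find_connector_refs ./k12-teacher-skills/plugin`. A skill could also call the connector's tools without naming the connector, so treat the list as a starting point rather than a complete inventory.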

## Quick start
There are two ways to use these skills:

**In Claude for Teachers:**
If you have a Claude for Teachers account, these skills are already installed for you, so no extra setup is needed.

**In other places:**
Load the plugin or skills manually. For instance, in Claude Code:

```
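# Clone the repo
git clone https://github.com/anthropics/k12-teacher-skills
# Add the local clone as a plugin marketplace
claude plugin marketplace add ./k12-teacher-skills
# Install the k12-education plugin from that marketplace
claude plugin install k12-education@k12-teacher-skills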
```
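
To load the skills on their own instead of the whole plugin, you could copy each skill folder into the directory your agent reads skills from. This is a minimal sketch, assuming each skill is a self-contained folder under `plugin/` with a `SKILL.md` file; `copy_skills` is a hypothetical helper, not part of this repo.

```shell
# Hypothetical helper: copy every skill folder found under $1 into $2.
# Assumption: a skill folder is any directory containing a SKILL.md file.
copy_skills() {
  src="$1"
  dest="$2"
  mkdir -p "$dest" || return 1
  find "$src" -type f -name SKILL.md | while IFS= read -r manifest; do
    # Copy the whole folder so supporting files stay with the skill.
    # Files with the same path already in the destination are overwritten.
    cp -R "$(dirname "$manifest")" "$dest/"
  done
}
```

For example, `copy_skills ./k12-teacher-skills/plugin ~/.claude/skills` targets what is assumed here to be Claude Code's personal skills directory. Anything stored outside the skill folders, such as the bundled MCP servers if they are configured at the plugin level, would not be copied.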

## Layout

- `plugin/` - Main skill content bundled as a plugin; also includes teacher-focused 3rd party MCP servers that are available for users to enable
- `evals/` - Contains our evaluation framework and how to adapt them for your use case
