# Security Policy

Thank you for helping us keep this project and the systems it interacts with secure.

## Reporting Security Issues

This repository is maintained by [Anthropic](https://www.anthropic.com/).

The security of our systems and user data is Anthropic’s top priority. We appreciate
the work of security researchers who act in good faith to identify and report potential
vulnerabilities.

Our security program is managed on HackerOne, and we ask that any validated vulnerability in
this project be reported through the HackerOne
[submission form](https://hackerone.com/4f1f16ba-10d3-4d09-9ecc-c721aad90f24/embedded_submissions/new).

## Anthropic Bug Bounty

Our Bug Bounty Program Guidelines are defined on our [HackerOne program page](https://hackerone.com/anthropic).